# Connectors

## How tool references work

Plugin files use `~~category` as a placeholder for whichever tool the user has connected in that category. For example, `~~data warehouse` might mean Snowflake, BigQuery, or any other warehouse with a Model Context Protocol (MCP) server.
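
One way to picture the convention is as a lookup from category to connected tool. This is a minimal sketch, assuming plain text substitution, and it is not necessarily how plugin files are actually processed. The `resolve_placeholders` helper, the `connected` mapping, and the sample workflow step are all hypothetical.

```python
import re


def resolve_placeholders(text, connected):
    """Hypothetical helper: replace each known ~~category with its tool name."""
    if not connected:
        return text
    # Category names can contain spaces, so match the known names explicitly.
    # Longer names go first so a shorter name cannot shadow a longer one.
    categories = sorted(connected, key=len, reverse=True)
    pattern = re.compile("~~(" + "|".join(map(re.escape, categories)) + r")\b")
    return pattern.sub(lambda match: connected[match.group(1)], text)


# Assumption: the tools one particular user happens to have connected.
connected = {"data warehouse": "BigQuery", "chat": "Slack"}

step = "Pull balances from ~~data warehouse and post the summary to ~~chat."
print(resolve_placeholders(step, connected))
# Pull balances from BigQuery and post the summary to Slack.
```

In this sketch, a placeholder with no connected tool is left unchanged, so a missing connector stays visible in the text.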

Plugins are **tool-agnostic**: they describe workflows in terms of categories (data warehouse, chat, project tracker, etc.) rather than specific products. The `.mcp.json` file pre-configures specific MCP servers, but any other MCP server in the same category also works.
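
As a rough illustration, switching products within a category could amount to replacing one server entry with another. This sketch assumes `.mcp.json` holds an `mcpServers` object whose entries have `type` and `url` fields; check the actual file before relying on that shape. The server names, the `example.com` URLs, and the `swap_server` helper are hypothetical.

```python
import json

# Assumption: the mcpServers/type/url layout. Names and URLs are hypothetical.
config = json.loads("""
{
  "mcpServers": {
    "bigquery": {"type": "http", "url": "https://bigquery.example.com/mcp"},
    "slack": {"type": "http", "url": "https://slack.example.com/mcp"}
  }
}
""")


def swap_server(config, old_name, new_name, entry):
    """Hypothetical helper: return a new config with one server replaced."""
    servers = {
        name: settings
        for name, settings in config["mcpServers"].items()
        if name != old_name
    }
    servers[new_name] = entry
    # Build a new top-level dict so the original config is not modified.
    return {**config, "mcpServers": servers}


# Replace one data warehouse server with another in the same category.
updated = swap_server(
    config,
    "bigquery",
    "redshift",
    {"type": "http", "url": "https://redshift.example.com/mcp"},
)
print(json.dumps(updated, indent=2))
```

Only the server configuration changes here. Workflow text that refers to `~~data warehouse` needs no edit, because it names the category and not the product.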

## Connectors for this plugin

| Category | Placeholder | Included servers | Other options |
|----------|-------------|-----------------|---------------|
| Data warehouse | `~~data warehouse` | Snowflake\*, Databricks\*, BigQuery | Redshift, PostgreSQL |
| Email | `~~email` | Microsoft 365 | None listed |
| Office suite | `~~office suite` | Microsoft 365 | None listed |
| Chat | `~~chat` | Slack | Microsoft Teams |
| ERP / Accounting | `~~erp` | None (no supported MCP servers yet) | NetSuite, SAP, QuickBooks, Xero |
| Analytics / BI | `~~analytics` | None (no supported MCP servers yet) | Tableau, Looker, Power BI |

\* Placeholder entry: the MCP URL for this server is not yet configured.
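
To see which servers still need a URL, a check along these lines may help. It is a minimal sketch that reads the `mcpServers` section of `.mcp.json` and lists the entries with no URL configured. The `missing_urls` helper, the sample entries, and the `example.com` URL are hypothetical.

```python
import json


def missing_urls(config):
    """Hypothetical helper: list HTTP servers with no URL configured."""
    return sorted(
        name
        for name, settings in config.get("mcpServers", {}).items()
        if settings.get("type") == "http" and not settings.get("url")
    )


# Sample data: two entries with no URL configured yet.
config = json.loads("""
{
  "mcpServers": {
    "snowflake": {"type": "http", "url": ""},
    "databricks": {"type": "http", "url": ""},
    "bigquery": {"type": "http", "url": "https://bigquery.example.com/mcp"}
  }
}
""")

print(missing_urls(config))
# ['databricks', 'snowflake']
```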
