# Finance & Accounting Plugin

A finance and accounting plugin designed primarily for [Cowork](https://claude.com/product/cowork), Anthropic's agentic desktop application. It also works in Claude Code. The plugin covers month-end close, journal entry preparation, account reconciliation, financial statement generation, variance analysis, and SOX audit support.

> **Important**: This plugin assists with finance and accounting workflows but does not provide financial, tax, or audit advice. All outputs should be reviewed by qualified financial professionals before use in financial reporting, regulatory filings, or audit documentation.

## Installation

```bash
claude plugin marketplace add anthropics/knowledge-work-plugins
claude plugin install finance@knowledge-work-plugins
```

## Commands

| Command | Description |
|---------|-------------|
| `/journal-entry` | Journal entry preparation: generate accrual, fixed asset, prepaid, payroll, and revenue entries with balanced debits and credits and supporting detail |
| `/reconciliation` | Account reconciliation: compare GL balances to subledger, bank, or third-party balances and identify reconciling items |
| `/income-statement` | Income statement generation: produce a P&L with period-over-period comparison and variance analysis |
| `/variance-analysis` | Variance (flux) analysis: decompose variances into drivers, with narrative explanations and waterfall analysis |
| `/sox-testing` | SOX compliance testing: generate sample selections, testing workpapers, and control assessments |
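
Every journal entry must have total debits equal to total credits, which is a quick first check when reviewing `/journal-entry` output. Below is a minimal sketch of that check, assuming the entry is saved as `account,debit,credit` rows with amounts in cents. The row format, the `check_balanced` helper, and the amounts are hypothetical and not part of the plugin.

```bash
# Hypothetical helper (not part of the plugin).
# Reads "account,debit,credit" rows on stdin; amounts are integer cents (assumed format).
check_balanced() {
  awk -F, '
    { debits += $2; credits += $3 }
    END {
      if (debits == credits) { print "balanced" }
      else { printf "out of balance by %d\n", debits - credits }
    }'
}

# Illustrative accrual: two expense debits offset by one liability credit.
check_balanced <<'EOF'
Professional Fees Expense,250000,0
Utilities Expense,75000,0
Accrued Liabilities,0,325000
EOF
# prints: balanced
```

Working in whole cents keeps the sums exact, so the equality test does not need a rounding tolerance.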

## Skills

| Skill | Description |
|-------|-------------|
| `journal-entry-prep` | JE preparation best practices, standard accrual types, supporting documentation requirements, and review workflows |
| `reconciliation` | Methodology for GL-to-subledger, bank, and intercompany reconciliations, including categorization and aging of reconciling items |
| `financial-statements` | Income statement, balance sheet, and cash flow statement formats with GAAP presentation and flux analysis methodology |
| `variance-analysis` | Variance decomposition techniques (price/volume, rate/mix), materiality thresholds, narrative generation, and waterfall charts |
| `close-management` | Month-end close checklist, task sequencing, dependencies, status tracking, and common close activities by day |
| `audit-support` | SOX 404 control testing methodology, sample selection, documentation standards, and deficiency classification |
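
To illustrate the price/volume technique listed under `variance-analysis`, here is a minimal sketch using one common convention: the volume effect is valued at the prior price and the price effect at the current volume, so the two effects sum to the total variance. The skill's price/volume formula uses the same convention. The `price_volume` helper and the figures are hypothetical.

```bash
# Hypothetical helper (not part of the plugin). All arguments are integers.
# Usage: price_volume <prior_price> <prior_qty> <current_price> <current_qty>
price_volume() {
  local p0=$1 q0=$2 p1=$3 q1=$4
  local volume=$(( (q1 - q0) * p0 ))   # quantity change valued at the prior price
  local price=$(( (p1 - p0) * q1 ))    # price change applied to the current quantity
  local total=$(( p1 * q1 - p0 * q0 )) # equals volume + price
  echo "volume=$volume price=$price total=$total"
}

# Illustrative figures: 1,000 units at 10 grows to 1,200 units at 11.
price_volume 10 1000 11 1200
# prints: volume=2000 price=1200 total=3200
```

This convention assigns the joint price-and-volume effect to the price line; some teams report that joint effect as a separate third driver instead.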

## Example Workflows

### Month-End Close

1. Run `/journal-entry ap-accrual 2024-12` to generate AP accrual entries
2. Run `/journal-entry prepaid 2024-12` to amortize prepaid expenses
3. Run `/journal-entry fixed-assets 2024-12` to book depreciation
4. Run `/reconciliation cash 2024-12` to reconcile bank accounts
5. Run `/reconciliation accounts-receivable 2024-12` to reconcile the AR subledger to the GL
6. Run `/income-statement monthly 2024-12` to generate the P&L with flux analysis
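
The arithmetic behind steps 2 to 4 can be spot-checked by hand. The following sketch assumes straight-line amortization and depreciation and a simple bank reconciliation with deposits in transit, outstanding checks, and unrecorded bank fees as the only reconciling items. The helper names and amounts (in cents) are hypothetical, and the commands may apply other methods.

```bash
# Hypothetical helpers (not part of the plugin). Amounts are integer cents.

# Monthly straight-line charge: (cost - salvage) / months.
# Integer division drops any remainder, which would need a final-month true-up.
straight_line() {
  local cost=$1 salvage=$2 months=$3
  echo $(( (cost - salvage) / months ))
}

# Adjusted bank balance minus adjusted book balance; 0 means fully reconciled.
bank_rec_difference() {
  local bank=$1 deposits_in_transit=$2 outstanding_checks=$3
  local gl=$4 unrecorded_fees=$5
  local adjusted_bank=$(( bank + deposits_in_transit - outstanding_checks ))
  local adjusted_book=$(( gl - unrecorded_fees ))
  echo $(( adjusted_bank - adjusted_book ))
}

straight_line 1200000 0 12         # prepaid over 12 months; prints: 100000
straight_line 6000000 600000 60    # asset over 60 months;   prints: 90000
bank_rec_difference 10500000 300000 800000 10002500 2500   # prints: 0
```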

### Variance Analysis

1. Run `/variance-analysis revenue 2024-Q4 vs 2024-Q3` to analyze revenue variances
2. Run `/variance-analysis opex 2024-12 vs budget` to investigate operating expense variances
3. Review the waterfall analysis and provide context on unexplained variances
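
A waterfall bridges the starting figure (budget or prior period) to the actual figure one driver at a time, and whatever the drivers do not cover is the unexplained variance. Here is a minimal sketch of that bridge, assuming drivers arrive as `name,amount` rows. The `waterfall` helper, the row format, the driver names, and the amounts are hypothetical.

```bash
# Hypothetical helper (not part of the plugin).
# Usage: waterfall <budget> <actual>, with "name,amount" driver rows on stdin.
# Output columns: step, change, running total.
waterfall() {
  awk -F, -v budget="$1" -v actual="$2" '
    BEGIN { running = budget + 0; printf "Budget,,%d\n", running }
    { running += $2; printf "%s,%+d,%d\n", $1, $2, running }
    END { printf "Unexplained,%+d,%d\n", actual - running, actual }'
}

# Illustrative opex bridge from a budget of 500 to an actual of 560.
waterfall 500 560 <<'EOF'
Headcount,40
Software,15
Travel,-10
EOF
# prints:
# Budget,,500
# Headcount,+40,540
# Software,+15,555
# Travel,-10,545
# Unexplained,+15,560
```

The `Unexplained` row is the amount that step 3 asks you to provide context for.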

### SOX Testing

1. Run `/sox-testing revenue-recognition 2024-Q4` to generate revenue control testing workpapers
2. Run `/sox-testing procure-to-pay 2024-Q4` to test procurement controls
3. Review sample selections and document test results
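
When reviewing sample selections, it helps to be able to re-perform them. The sketch below uses systematic (fixed-interval) sampling over a population numbered from 1. It is one common selection method, not necessarily the one `/sox-testing` uses; the `systematic_sample` helper, population size, sample size, and start point are hypothetical.

```bash
# Hypothetical helper (not part of the plugin).
# Usage: systematic_sample <population_size> <sample_size> <start>
# <start> should be chosen at random between 1 and the interval.
systematic_sample() {
  local population=$1 sample_size=$2 start=$3
  local interval=$(( population / sample_size ))  # rounds down
  local i=0
  while [ "$i" -lt "$sample_size" ]; do
    echo $(( start + i * interval ))              # item number to test
    i=$(( i + 1 ))
  done
}

# Illustrative run: 5 items out of 250, so the interval is 50.
systematic_sample 250 5 17
# prints 17, 67, 117, 167, 217 (one per line)
```

Recording the start point in the workpaper lets a reviewer reproduce the same selection.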

## MCP Integration

> If you see unfamiliar placeholders or need to check which tools are connected, see [CONNECTORS.md](CONNECTORS.md).

This plugin works best when connected to your financial data sources through MCP (Model Context Protocol) servers. Add the servers that match your systems to `.mcp.json`. The main categories are:

### ERP / Accounting System

Connect the MCP server for your ERP (e.g., NetSuite, SAP) to pull trial balances, subledger data, and journal entries automatically.

### Data Warehouse

Connect the MCP server for your data warehouse (e.g., Snowflake, BigQuery) to query financial data, run variance analysis, and pull historical comparisons.

### Spreadsheets

Connect spreadsheet tools (e.g., Google Sheets, Excel) for workpaper generation, reconciliation templates, and financial model updates.

### Analytics / BI

Connect your BI platform (e.g., Tableau, Looker) to pull dashboards, KPIs, and trend data for variance explanations.

> **Note:** Connect your ERP and data warehouse MCP servers to pull financial data automatically. Without these, you can paste data or upload files for analysis.

## Configuration

Add your data source MCP servers to the `mcpServers` section of `.mcp.json` in this plugin's directory. The `recommendedCategories` field lists the types of integrations the plugin can make use of:

- `erp-accounting`: ERP or accounting system for GL, subledger, and JE data
- `data-warehouse`: Data warehouse for financial queries and historical data
- `spreadsheets`: Spreadsheet tools for workpaper generation
- `analytics-bi`: BI tools for dashboards and KPI data
- `documents`: Document storage for policies, memos, and supporting documentation
- `email`: Email for sending reports and requesting approvals
- `chat`: Team communication for close status updates and questions
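
As a rough guide to the shape of `mcpServers`, the sketch below writes one remote (HTTP) entry and one local (command-based) entry to a scratch file, assuming Claude Code's `.mcp.json` layout. The server names, URL, command path, arguments, and scratch filename are placeholders; take the real values from your vendor's MCP server documentation.

```bash
# Writes to a scratch file so an existing .mcp.json is not overwritten.
# Assumption: every name, URL, path, and argument below is a placeholder.
# The quoted 'EOF' stops the shell from expanding anything in the JSON.
cat > mcp.example.json <<'EOF'
{
  "mcpServers": {
    "my-erp": {
      "type": "http",
      "url": "https://erp.example.com/mcp"
    },
    "my-warehouse": {
      "command": "/path/to/warehouse-mcp-server",
      "args": ["--example-flag"]
    }
  }
}
EOF
```

After filling in real values, copy the entries into the existing `mcpServers` section of `.mcp.json` so the file's other fields stay intact.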
